# Component Reference

The full menu of pre-built components available in every breakout's `config.py`.

---

## Tool categories

Set via `TOOL_CATEGORIES = [...]` in your breakout's config.

| Category | Tools | Reads from | Useful for |
|---|---|---|---|
| **`schedule`** | `get_calendar`, `find_meeting_slot`, `draft_email` | `calendar.json` | Chief of staff, exec assistants |
| **`knowledge`** | `search_knowledge_base`, `read_document` | `knowledge_base.json`, `documents.json` | Any agent that cites internal docs |
| **`support`** | `lookup_customer`, `get_ticket`, `list_open_tickets`, `add_ticket_note` | `customers.json`, `tickets.json` | Customer support, account management |
| **`ops`** | `get_service_status`, `query_metrics`, `get_recent_alerts`, `search_runbooks`, `read_runbook` | `services.json`, `alerts.json`, `runbooks.json` | SRE, incident response |
| **`code`** | `list_files`, `read_file`, `search_code` | *(any directory)* | Codebase exploration |
| **`memory`** | `save_memory`, `list_memories` | *(writes `memory_store.json`)* | Anything that should improve over time |

Full tool names follow the pattern `mcp__<category>__<tool>`, e.g., `mcp__support__lookup_customer`.
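
A minimal sketch of how a `TOOL_CATEGORIES` list could expand into full tool names. The category and tool names come from the table; the `CATEGORY_TOOLS` dict, the `full_tool_names()` helper, and the error on unknown categories are hypothetical and may not match what `tool_library.py` does.

```python
# Hypothetical lookup table; the entries mirror the tool categories table.
CATEGORY_TOOLS = {
    "schedule": ["get_calendar", "find_meeting_slot", "draft_email"],
    "knowledge": ["search_knowledge_base", "read_document"],
    "support": ["lookup_customer", "get_ticket", "list_open_tickets", "add_ticket_note"],
    "ops": [
        "get_service_status",
        "query_metrics",
        "get_recent_alerts",
        "search_runbooks",
        "read_runbook",
    ],
    "code": ["list_files", "read_file", "search_code"],
    "memory": ["save_memory", "list_memories"],
}


def full_tool_names(categories: list[str]) -> list[str]:
    """Hypothetical helper: expand categories into mcp__<category>__<tool> names."""
    names = []
    for category in categories:
        # Assumption: a misspelled category should fail loudly, not be skipped.
        if category not in CATEGORY_TOOLS:
            raise ValueError(f"unknown tool category: {category!r}")
        names.extend(f"mcp__{category}__{tool}" for tool in CATEGORY_TOOLS[category])
    return names


TOOL_CATEGORIES = ["support", "memory"]
for name in full_tool_names(TOOL_CATEGORIES):
    print(name)  # first line: mcp__support__lookup_customer
```

In this sketch a category is all-or-nothing: enabling `support` adds all four of its tools.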

**Source:** [`_shared/tool_library.py`](./_shared/tool_library.py)

---

## Sub-agents

Set via `SUBAGENTS = [...]` in your breakout's config.

| Name | Role | Needs tool categories | Model |
|---|---|---|---|
| **`researcher`** | Gathers info on a focused question | `knowledge` (at minimum) | haiku |
| **`summarizer`** | Condenses long content into key points | *(none)* | haiku |
| **`classifier`** | Categorizes / routes items | *(none)* | haiku |
| **`verifier`** | Fact-checks specific claims | `knowledge` | haiku |
| **`writer`** | Polishes rough notes into clean prose | *(none)* | haiku |
| **`procedure_runner`** | Walks through checklists step by step | `ops` | haiku |

If you enable a sub-agent without its required tool categories, it still runs but lacks the tools it depends on. The runner prints a warning when it detects this mismatch.
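
One way to picture that check is a set difference between what each sub-agent needs and what the config enables. This is a sketch, not the runner's code: the requirements come from the table, while `REQUIRED_CATEGORIES`, `missing_categories()`, and the warning text are hypothetical.

```python
# Hypothetical lookup table; the entries mirror the "Needs tool categories" column.
REQUIRED_CATEGORIES = {
    "researcher": {"knowledge"},
    "summarizer": set(),
    "classifier": set(),
    "verifier": {"knowledge"},
    "writer": set(),
    "procedure_runner": {"ops"},
}


def missing_categories(
    subagents: list[str], tool_categories: list[str]
) -> dict[str, list[str]]:
    """Hypothetical helper: map each under-equipped sub-agent to what it lacks."""
    enabled = set(tool_categories)
    gaps = {}
    for name in subagents:
        missing = REQUIRED_CATEGORIES[name] - enabled
        if missing:
            gaps[name] = sorted(missing)
    return gaps


TOOL_CATEGORIES = ["ops"]
SUBAGENTS = ["verifier", "procedure_runner", "writer"]

# Warn and carry on: a mismatch does not stop the run. The wording is illustrative.
for name, missing in missing_categories(SUBAGENTS, TOOL_CATEGORIES).items():
    print(f"warning: {name} needs {', '.join(missing)}")
# prints: warning: verifier needs knowledge
```

Adding `"knowledge"` to `TOOL_CATEGORIES` clears the warning in this example.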

**Source:** [`_shared/subagent_library.py`](./_shared/subagent_library.py)

---

## Other config knobs

| Knob | Default | What it does |
|---|---|---|
| `SYSTEM_PROMPT` | *(varies)* | The main agent's instructions; most iteration happens here |
| `DEFAULT_TASK` | *(varies)* | The default task, shown when you press Enter at the prompt |
| `MODEL` | `"claude-sonnet-4-6"` | Main agent model (`"claude-opus-4-6"` for quality, `"claude-haiku-4-5"` for speed) |
| `VERBOSITY` | `"verbose"` | `"verbose"` shows tool calls; `"normal"` hides them |
| `MAX_TURNS` | `30` | Safety cap on the number of turns in the agentic loop |
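
Putting the knobs together, a `config.py` for a support agent might look like the sketch below. The variable names and defaults come from this page; the choice of components, the prompt, and the task text are illustrative assumptions rather than the contents of any shipped breakout.

```python
# config.py (illustrative values for a hypothetical customer-support breakout)

# `knowledge` is included because the `verifier` sub-agent needs it.
TOOL_CATEGORIES = ["support", "knowledge", "memory"]
SUBAGENTS = ["classifier", "verifier", "writer"]

# Assumed wording; expect to iterate on this the most.
SYSTEM_PROMPT = (
    "You are a customer support agent. Look up the customer and ticket "
    "before answering, and cite internal docs for any policy claim."
)

# Assumed wording.
DEFAULT_TASK = "List the open tickets and suggest which one to handle first."

# Documented defaults, written out explicitly.
MODEL = "claude-sonnet-4-6"  # or "claude-opus-4-6" / "claude-haiku-4-5"
VERBOSITY = "verbose"  # "normal" hides tool calls
MAX_TURNS = 30
```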

---

## How it fits together

Your `config.py` → `_shared/agent_base.py:_build_options()` → `ClaudeAgentOptions` → SDK.

The `_build_options()` function follows the same pattern as `build_options()` in `01-guided-demo/agent.py`. Compare them side by side to see how the Lego-assembly version here generalizes the guided demo's flip-a-switch version.
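
A rough sketch of that assembly step, not the actual `_build_options()`. It returns a plain dict instead of a `ClaudeAgentOptions` so it runs without the SDK installed. The top-level dict keys match `ClaudeAgentOptions` fields; the trimmed lookup tables and `assemble_options()` are this sketch's own.

```python
from types import SimpleNamespace

# Hypothetical lookup tables, trimmed to two entries each from this page's tables.
CATEGORY_TOOLS = {
    "knowledge": ["search_knowledge_base", "read_document"],
    "memory": ["save_memory", "list_memories"],
}
SUBAGENT_SPECS = {
    "researcher": {"model": "haiku"},
    "writer": {"model": "haiku"},
}


def tool_names(categories: list[str]) -> list[str]:
    """Expand categories into mcp__<category>__<tool> names."""
    return [f"mcp__{c}__{tool}" for c in categories for tool in CATEGORY_TOOLS[c]]


def assemble_options(config) -> dict:
    """Hypothetical stand-in for _build_options()."""
    enabled = config.TOOL_CATEGORIES
    agents = {}
    for name in config.SUBAGENTS:
        spec = SUBAGENT_SPECS[name]
        agents[name] = {"model": spec["model"]}
    return {
        "system_prompt": config.SYSTEM_PROMPT,
        # Fall back to the documented defaults when a knob is not set.
        "model": getattr(config, "MODEL", "claude-sonnet-4-6"),
        "max_turns": getattr(config, "MAX_TURNS", 30),
        "allowed_tools": tool_names(enabled),
        "agents": agents,
    }


# SimpleNamespace stands in for an imported config.py module.
config = SimpleNamespace(
    TOOL_CATEGORIES=["knowledge", "memory"],
    SUBAGENTS=["researcher", "writer"],
    SYSTEM_PROMPT="Answer from internal docs.",
)
options = assemble_options(config)
print(options["allowed_tools"])
```

Because the function only loops over names and looks them up, adding a component to the sketch means adding a table entry rather than a new branch.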
