# 02 — Breakouts

**Pick a use case. Build an agent.**

Where the guided demo was a tour (flip a switch, watch what happens), the breakouts are Lego assembly. You get a box of pre-built components (tools and sub-agents), and you decide which to combine and how to instruct the resulting agent.

No code writing. Lots of prompt writing. Fast iteration.

---

## Pick a breakout

| Breakout | Use case | Good if you work on... |
|---|---|---|
| [**`00-warmup/`**](./00-warmup/) | Same briefing task as the demo, to ease into the breakout format | *(start here if new to breakouts)* |
| [**`chief-of-staff/`**](./chief-of-staff/) | Meeting prep, email drafting, exec briefings | Workflow automation, productivity, internal tools |
| [**`customer-support/`**](./customer-support/) | Ticket triage, KB-grounded responses, escalation judgment | Support, CX, customer-facing products |
| [**`sre-agent/`**](./sre-agent/) | Incident investigation, runbook execution, deploy correlation | Observability, infra, platform reliability |
| [**`account-intelligence/`**](./account-intelligence/) | Pre-renewal account review, churn risk detection | Sales ops, revenue, account management |
| [**`freeform/`**](./freeform/) | Blank canvas with the full component library | *(pick this if you have your own use case in mind)* |

---

## How it works

Every breakout has the same shape:

```
{breakout}/
├── config.py    ← YOU EDIT THIS. Component picks + system prompt.
├── run.py       ← Entry point. Don't touch.
├── README.md    ← Scenario, test prompts, what to try
└── data/        ← Mock JSON the tools read from
```

Every breakout also runs on the same shared framework in [`_shared/`](./_shared/).
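
Here is a minimal sketch that checks a folder against this layout and loads its config. `load_config` is a hypothetical name.

```python
import importlib.util
import tempfile
from pathlib import Path
from types import ModuleType

# The four entries every breakout folder contains.
EXPECTED = ("config.py", "run.py", "README.md", "data")


def load_config(breakouts_dir: Path, name: str) -> ModuleType:
    """Hypothetical helper: check the layout, then import <name>/config.py."""
    folder = breakouts_dir / name
    missing = [entry for entry in EXPECTED if not (folder / entry).exists()]
    if missing:
        raise FileNotFoundError(f"{name} is missing: {', '.join(missing)}")
    # Names like "sre-agent" contain hyphens, which an import statement
    # cannot spell, so load the file by path instead.
    spec = importlib.util.spec_from_file_location("breakout_config", folder / "config.py")
    module = importlib.util.module_from_spec(spec)
    spec.loader.exec_module(module)
    return module


# Build a throwaway breakout so the example runs anywhere.
with tempfile.TemporaryDirectory() as tmp:
    demo = Path(tmp) / "sre-agent"
    (demo / "data").mkdir(parents=True)
    (demo / "run.py").touch()
    (demo / "README.md").touch()
    # Sub-agents are set via SUBAGENTS in a breakout's config.
    (demo / "config.py").write_text('SUBAGENTS = ["summarizer"]\n')
    config = load_config(Path(tmp), "sre-agent")

print(config.SUBAGENTS)  # prints: ['summarizer']
```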

**You edit `config.py`. You run `./workshop breakout <name>`. That's the loop.**
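
To make "component picks + system prompt" concrete, a `config.py` for ticket triage could look roughly like this. The component names come from the toolbox; the prompt text is only a sample, so follow whatever your breakout's starting config actually uses.

```python
# Sample config.py.

# Tool categories the agent may call.
TOOL_CATEGORIES = ["support", "knowledge"]

# Sub-agents the main agent may delegate to.
SUBAGENTS = ["classifier", "verifier"]

# Instructions for the agent; most edits during a breakout land here.
SYSTEM_PROMPT = """\
You triage support tickets.
Ground every answer in the knowledge base.
If the knowledge base does not cover the issue, escalate instead of guessing.
"""
```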

---

## What's in the toolbox

→ **See [`COMPONENTS.md`](./COMPONENTS.md) for the full reference** — every tool category, every sub-agent, what each needs.

Quick summary:

| Component type | Options |
|---|---|
| **Tool categories** | `schedule` · `knowledge` · `support` · `ops` · `code` · `memory` |
| **Sub-agents** | `researcher` · `summarizer` · `classifier` · `verifier` · `writer` · `procedure_runner` |
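
Assuming components are picked by name, a typo is an easy way to lose one. This sketch checks a list of picks against the names in the table and suggests the closest match. `check_picks` is a hypothetical helper, not part of the workshop framework.

```python
from difflib import get_close_matches

# Names copied from the table above.
TOOL_CATEGORIES = ["schedule", "knowledge", "support", "ops", "code", "memory"]
SUB_AGENTS = ["researcher", "summarizer", "classifier",
              "verifier", "writer", "procedure_runner"]


def check_picks(picks: list[str], allowed: list[str]) -> list[str]:
    """Hypothetical helper: return one message per unrecognized pick."""
    problems = []
    for pick in picks:
        if pick in allowed:
            continue
        # Offer the single closest known name, if any is similar enough.
        close = get_close_matches(pick, allowed, n=1)
        hint = f" (did you mean '{close[0]}'?)" if close else ""
        problems.append(f"unknown '{pick}'{hint}")
    return problems


print(check_picks(["ops", "code"], TOOL_CATEGORIES))  # prints: []
for message in check_picks(["summariser", "writer"], SUB_AGENTS):
    print(message)  # prints: unknown 'summariser' (did you mean 'summarizer'?)
```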

---

## The iteration cycle

1. **Read your breakout's README:** understand the scenario and the mock data
2. **Run with the starting config:** this output is your baseline
3. **Change one thing in `config.py`:** add a sub-agent, tweak the prompt, or remove a tool category
4. **Re-run the same test prompt:** did the output get better or worse?
5. **Repeat:** spend most of your time on steps 3–4

Component selection usually stabilizes in the first 10 minutes. **Prompt tuning is where the real work is.**
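
Changing one thing per run is what lets you attribute a better or worse result to a specific edit. A minimal sketch of that discipline, with each config snapshotted as a dict; the `changed_fields` helper is hypothetical.

```python
def changed_fields(before: dict, after: dict) -> list[str]:
    """Hypothetical helper: list the keys whose values differ between snapshots."""
    keys = before.keys() | after.keys()  # include keys added or removed
    return sorted(k for k in keys if before.get(k) != after.get(k))


# A snapshot of the starting config.
baseline = {
    "TOOL_CATEGORIES": ["ops", "code", "knowledge"],
    "SUBAGENTS": ["researcher"],
    "SYSTEM_PROMPT": "Investigate the incident.",
}
# One edit: add a sub-agent and leave everything else alone.
trial = {**baseline, "SUBAGENTS": ["researcher", "verifier"]}

print(changed_fields(baseline, trial))  # prints: ['SUBAGENTS']
```

If that list ever holds more than one entry, a change in output can't be pinned to a single edit.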

---

## If you finish early

- **Go adversarial:** try to make your agent give a wrong answer. What prompt change would have prevented it?
- **Swap scenarios:** copy another breakout's `data/` into yours — does your prompt still hold up?
- **Extend the library:** see [`../extend/`](../extend/) for recipes on adding your own tools and breakouts
- **Understand the plumbing:** [`_shared/agent_base.py:_build_options()`](./_shared/agent_base.py) translates your config into SDK options. It's the same pattern as `01-guided-demo/agent.py:build_options()`. Compare them.
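
For the scenario swap, it helps to keep your original mock data so you can switch back. One possible approach is sketched here; `swap_data`, `restore_data`, and the `data.orig` backup folder are hypothetical names, and the sketch replaces `data/` outright rather than merging the two folders.

```python
import shutil
from pathlib import Path


def swap_data(source: Path, target: Path) -> None:
    """Hypothetical helper: replace target/data with a copy of source/data."""
    incoming = source / "data"
    if not incoming.is_dir():
        raise FileNotFoundError(incoming)  # fail before touching the target
    data, backup = target / "data", target / "data.orig"  # backup name is assumed
    if backup.exists():
        shutil.rmtree(data)   # already swapped once; keep the first backup
    else:
        data.rename(backup)   # first swap; set the original data aside
    shutil.copytree(incoming, data)


def restore_data(target: Path) -> None:
    """Hypothetical helper: undo swap_data by moving the backup into place."""
    backup = target / "data.orig"
    if not backup.is_dir():
        raise FileNotFoundError(backup)  # nothing to restore
    shutil.rmtree(target / "data")
    backup.rename(target / "data")
```

From this folder, `swap_data(Path("sre-agent"), Path("customer-support"))` would give the support breakout the SRE data.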
